# Simple Chat App

A minimal chat application demonstrating the Claude Agent SDK.

## Architecture

- **Frontend**: React + Vite + Tailwind CSS
- **Backend**: Node.js + Express + WebSocket (ws)
- **Agent**: Claude Agent SDK integrated directly on the server
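
One way these layers could fit together is for the server to relay each agent event to the browser as a JSON frame. This is a minimal sketch, assuming the agent can be consumed as an async stream. `AgentEvent`, `Agent`, `relayToClient`, and `echoAgent` are hypothetical names, not Claude Agent SDK exports; only the outgoing frame shapes come from this app's WebSocket protocol.

```typescript
// Assumption: these types are hypothetical stand-ins, not SDK types.
type AgentEvent =
  | { kind: "text"; text: string }
  | { kind: "tool"; name: string; input: Record<string, unknown> };

type Agent = (prompt: string) => AsyncIterable<AgentEvent>;

// Hypothetical helper: forwards each agent event as one JSON frame, then
// sends "result" on completion or "error" if anything in the loop throws.
async function relayToClient(
  agent: Agent,
  prompt: string,
  send: (frame: string) => void,
): Promise<void> {
  try {
    for await (const event of agent(prompt)) {
      if (event.kind === "text") {
        send(JSON.stringify({ type: "assistant_message", content: event.text }));
      } else {
        send(
          JSON.stringify({ type: "tool_use", toolName: event.name, toolInput: event.input }),
        );
      }
    }
    send(JSON.stringify({ type: "result", success: true }));
  } catch (err) {
    const error = err instanceof Error ? err.message : String(err);
    send(JSON.stringify({ type: "error", error }));
  }
}

// Hypothetical stub agent that echoes the prompt, for trying the relay offline.
async function* echoAgent(prompt: string): AsyncIterable<AgentEvent> {
  yield { kind: "text", text: `You said: ${prompt}` };
}

void relayToClient(echoAgent, "hi", (frame) => console.log(frame));
```

Passing `send` as a callback keeps the relay independent of the socket library, so it can be tested without opening a connection.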

## Running the App

```bash
cd simple-chatapp
npm install
npm run dev
```

This starts both servers:
- Backend server on http://localhost:3001
- Vite dev server on http://localhost:5173

Open http://localhost:5173 in a browser to use the app.
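
Because the two servers listen on different ports, the frontend needs a way to reach the backend. A minimal sketch of one common option, a Vite dev proxy, follows. The `root` value and both proxy rules are assumptions; the project's actual `vite.config.ts` may differ (for example, the client may call port 3001 directly), and plugins are omitted.

```typescript
import { defineConfig } from "vite";

export default defineConfig({
  root: "client", // Assumption: index.html is served from client/
  server: {
    port: 5173,
    proxy: {
      // Assumption: forward REST calls to the backend
      "/api": "http://localhost:3001",
      // Assumption: forward WebSocket upgrade requests to the backend
      "/ws": { target: "ws://localhost:3001", ws: true },
    },
  },
});
```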

## Project Structure

```
simple-chatapp/
├── client/                    # React frontend
│   ├── App.tsx               # Main app component
│   ├── index.tsx             # Entry point
│   ├── index.html            # HTML template
│   ├── globals.css           # Tailwind CSS
│   ├── components/
│   │   ├── ChatList.tsx      # Left sidebar with chat list
│   │   └── ChatWindow.tsx    # Main chat interface
│   └── hooks/
│       └── useWebSocket.ts   # WebSocket hook
├── server/                    # Node.js backend
│   ├── server.ts             # Express server (REST + WebSocket)
│   ├── ai-client.ts          # Claude Agent SDK wrapper
│   ├── session.ts            # Chat session management
│   ├── chat-store.ts         # In-memory chat storage
│   └── types.ts              # TypeScript types
├── package.json
├── tsconfig.json
├── vite.config.ts
├── tailwind.config.js
└── postcss.config.js
```

## API Endpoints

### REST API

- `GET /api/chats` - List all chats
- `POST /api/chats` - Create a new chat
- `GET /api/chats/:id` - Get a chat's details
- `DELETE /api/chats/:id` - Delete a chat
- `GET /api/chats/:id/messages` - Get a chat's messages
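
The `GET` and `DELETE` routes above can be wrapped in a small client. This is a minimal sketch, assuming JSON responses. `FetchLike` and `createChatApi` are hypothetical names, and response bodies are left as `unknown` because their shapes are not documented here.

```typescript
// Hypothetical type: the subset of fetch this client relies on.
type FetchLike = (
  url: string,
  init?: { method?: string },
) => Promise<{ ok: boolean; status: number; json(): Promise<unknown> }>;

// Hypothetical helper: one method per GET and DELETE route.
function createChatApi(fetchFn: FetchLike, baseUrl = "http://localhost:3001") {
  // Sends the request and throws on any non-2xx status.
  async function request(method: string, path: string) {
    const res = await fetchFn(`${baseUrl}${path}`, { method });
    if (!res.ok) {
      throw new Error(`${method} ${path} failed with status ${res.status}`);
    }
    return res;
  }

  const chatPath = (id: string) => `/api/chats/${encodeURIComponent(id)}`;

  return {
    listChats: async () => (await request("GET", "/api/chats")).json(),
    getChat: async (id: string) => (await request("GET", chatPath(id))).json(),
    // The body is not parsed here.
    deleteChat: async (id: string) => {
      await request("DELETE", chatPath(id));
    },
    getMessages: async (id: string) =>
      (await request("GET", `${chatPath(id)}/messages`)).json(),
  };
}
```

With the backend running, `createChatApi(fetch).listChats()` would call `GET /api/chats`. Taking `fetch` as a parameter makes it easy to substitute a stub in tests.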

### WebSocket (`ws://localhost:3001/ws`)

**Client -> Server:**
- `{ type: "subscribe", chatId: string }` - Subscribe to a chat
- `{ type: "chat", chatId: string, content: string }` - Send a message to a chat
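
The two client messages above map naturally onto a discriminated union. This is a minimal sketch, assuming messages travel as JSON text frames. `ClientMessage`, `SocketLike`, and `startChat` are hypothetical names.

```typescript
type ClientMessage =
  | { type: "subscribe"; chatId: string }
  | { type: "chat"; chatId: string; content: string };

// Hypothetical type: any object with a send method, such as a browser WebSocket.
interface SocketLike {
  send(data: string): void;
}

// Hypothetical helper: subscribes to a chat, then sends one message to it.
function startChat(socket: SocketLike, chatId: string, content: string): void {
  const messages: ClientMessage[] = [
    { type: "subscribe", chatId },
    { type: "chat", chatId, content },
  ];
  for (const message of messages) {
    // Assumption: one JSON text frame per message.
    socket.send(JSON.stringify(message));
  }
}
```

With a browser `WebSocket`, call `startChat` from the `open` handler, because `send` throws while the socket is still connecting.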

**Server -> Client:**
- `{ type: "connected" }` - Connection established
- `{ type: "history", messages: [...] }` - Chat history
- `{ type: "assistant_message", content: string }` - Response from the agent
- `{ type: "tool_use", toolName: string, toolInput: {...} }` - Agent is using a tool
- `{ type: "result", success: boolean }` - Query finished
- `{ type: "error", error: string }` - An error occurred
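
A client can dispatch on the `type` field of the server messages above. This is a minimal sketch, assuming JSON text frames from a trusted server (there is no runtime validation). `ServerMessage` and `describeFrame` are hypothetical names, and the elided `messages` and `toolInput` shapes are typed loosely.

```typescript
type ServerMessage =
  | { type: "connected" }
  | { type: "history"; messages: unknown[] } // Assumption: element shape unspecified
  | { type: "assistant_message"; content: string }
  | { type: "tool_use"; toolName: string; toolInput: Record<string, unknown> }
  | { type: "result"; success: boolean }
  | { type: "error"; error: string };

// Hypothetical helper: turns one raw frame into a line of display text.
function describeFrame(frame: string): string {
  // Assumption: the frame is valid JSON matching ServerMessage; the cast does not check this.
  const message = JSON.parse(frame) as ServerMessage;
  switch (message.type) {
    case "connected":
      return "Connected";
    case "history":
      return `Loaded ${message.messages.length} message(s)`;
    case "assistant_message":
      return message.content;
    case "tool_use":
      return `Using tool: ${message.toolName}`;
    case "result":
      return message.success ? "Done" : "Failed";
    case "error":
      return `Error: ${message.error}`;
  }
}

console.log(describeFrame('{"type":"result","success":true}')); // prints "Done"
```

Under `strict` mode, adding a new member to the union without a matching `case` makes the compiler reject the function, since it could then finish without returning a string.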

## Notes

- Chats are stored in memory, so all data is lost when the server restarts
- The agent has access to these tools: Bash, Read, Write, Edit, Glob, Grep, WebSearch, WebFetch
- Vite serves the frontend in development, with hot reload
- tsx runs the backend TypeScript
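
To show why a restart loses data, here is a minimal sketch of an in-memory store, assuming a `Map` keyed by chat ID. `StoredMessage`, `InMemoryChatStore`, its methods, and the counter-based IDs are hypothetical and may not match `chat-store.ts`.

```typescript
// Hypothetical shape for a stored message.
interface StoredMessage {
  role: "user" | "assistant";
  content: string;
}

// Hypothetical store: all state lives in this object and nothing is written to disk.
class InMemoryChatStore {
  private chats = new Map<string, StoredMessage[]>();
  private nextId = 1;

  // Assumption: IDs come from a simple counter.
  create(): string {
    const id = `chat-${this.nextId++}`;
    this.chats.set(id, []);
    return id;
  }

  // Throws if the chat does not exist.
  addMessage(id: string, message: StoredMessage): void {
    const messages = this.chats.get(id);
    if (!messages) throw new Error(`Unknown chat: ${id}`);
    messages.push(message);
  }

  // Returns a shallow copy of the list, or undefined for an unknown chat.
  getMessages(id: string): StoredMessage[] | undefined {
    return this.chats.get(id)?.slice();
  }

  // Returns true if the chat existed and was removed.
  delete(id: string): boolean {
    return this.chats.delete(id);
  }
}
```

A restarted server process would construct a new store with an empty `Map`, so earlier chats can no longer be found.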
