# Simple Chat App

A demo chat application using the Claude Agent SDK with a React frontend and Express backend.

![Architecture Diagram](diagram.png)

## Getting Started

### Prerequisites

- Node.js 18+
- Claude Agent SDK credentials (set the `ANTHROPIC_API_KEY` environment variable)
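
Both prerequisites can be checked before starting the app. This is a minimal sketch: `missingPrerequisites` is a hypothetical helper, not part of this repo, and it only checks that the key is set, not that it is valid.

```typescript
// Hypothetical helper: returns one message per unmet prerequisite.
function missingPrerequisites(
  nodeVersion: string,
  env: Record<string, string | undefined>,
): string[] {
  const problems: string[] = [];

  // The version string looks like "18.19.0"; only the major number matters here.
  const major = Number.parseInt(nodeVersion.split(".")[0], 10);
  if (!(major >= 18)) {
    problems.push(`Node.js 18+ is required (found ${nodeVersion})`);
  }

  // An empty string counts as unset.
  if (!env.ANTHROPIC_API_KEY) {
    problems.push("ANTHROPIC_API_KEY is not set");
  }

  return problems;
}

// Print a warning for each problem found in the current process.
for (const problem of missingPrerequisites(process.versions.node, process.env)) {
  console.warn(problem);
}
```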

### Installation

```bash
npm install
```

### Running

```bash
npm run dev
```

This starts both servers:
- **Backend** (Express + WebSocket) on http://localhost:3001
- **Frontend** (Vite + React) on http://localhost:5173

Open http://localhost:5173 in your browser.

## Production Considerations

This app is a demo. Before using it in production, consider the following:

1. **Isolate the Agent SDK** - Move the SDK into a separate container or service. The agent has access to tools such as Bash, file system operations, and web requests, so isolating it limits what those tools can reach.

2. **Persistent storage** - Replace the in-memory `ChatStore` with a database. Currently, all chats are lost when the server restarts.

3. **Transcript syncing** - For agent sessions to survive server restarts, save and restore the SDK's conversation transcripts. The SDK maintains internal state for multi-turn conversations, and that state must be kept in sync with your storage.

4. **Authentication** - Add user authentication and authorization. Currently, anyone can access any chat.
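
For isolating the SDK, one option is to have the Express backend forward prompts over HTTP to a separate agent service instead of calling the SDK in-process. This is a minimal sketch of the backend side; the `askAgentService` helper, the `/messages` endpoint, and the request and reply shapes are all assumptions, not part of this repo or the SDK.

```typescript
// Assumed reply shape from the hypothetical agent service.
type AgentReply = { text: string };

// Hypothetical helper: sends one prompt to the isolated service and returns its reply.
async function askAgentService(
  baseUrl: string,
  chatId: string,
  prompt: string,
  fetchImpl: typeof fetch = fetch, // fetch is a global in Node.js 18+
): Promise<string> {
  // "/messages" is an assumed endpoint name.
  const response = await fetchImpl(new URL("/messages", baseUrl), {
    method: "POST",
    headers: { "Content-Type": "application/json" },
    body: JSON.stringify({ chatId, prompt }),
  });

  if (!response.ok) {
    throw new Error(`Agent service returned HTTP ${response.status}`);
  }

  const reply = (await response.json()) as AgentReply;
  return reply.text;
}
```

With this split, the agent's Bash and file system tools would act inside the service's container rather than on the web server. The sketch waits for a complete reply, so streaming would need a different transport.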
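
For persistent storage, the key change is that chats are loaded at startup and written on every update. This sketch swaps in a JSON file as a stand-in for a real database; `FileChatStore`, its methods, and the `Message` shape are hypothetical and may not match the actual `ChatStore` interface.

```typescript
import { existsSync, readFileSync, renameSync, writeFileSync } from "node:fs";

// Assumed message shape.
type Message = { role: "user" | "assistant"; content: string };

// Hypothetical store: a JSON file stands in for a database.
class FileChatStore {
  private readonly path: string;
  private readonly chats: Map<string, Message[]>;

  constructor(path: string) {
    this.path = path;
    // Reload chats saved by a previous run, if any.
    const saved: [string, Message[]][] = existsSync(path)
      ? JSON.parse(readFileSync(path, "utf8"))
      : [];
    this.chats = new Map(saved);
  }

  getMessages(chatId: string): Message[] {
    return this.chats.get(chatId) ?? [];
  }

  addMessage(chatId: string, message: Message): void {
    this.chats.set(chatId, [...this.getMessages(chatId), message]);
    // Write to a temp file, then rename, so the main file is never half-written.
    const tempPath = `${this.path}.tmp`;
    writeFileSync(tempPath, JSON.stringify(Array.from(this.chats.entries())));
    renameSync(tempPath, this.path);
  }
}
```

Rewriting the whole file on each message only suits a single process with little data, which is why a database is the better production choice.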
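
For transcript syncing, the general pattern is to back up a session's transcript after each turn and restore it before resuming. This is a minimal sketch, assuming the SDK keeps one `<sessionId>.jsonl` file per session in a known local directory; that layout and the `TranscriptSync` class are assumptions, so check the SDK documentation for the real location and format.

```typescript
import { existsSync, mkdirSync, readFileSync, writeFileSync } from "node:fs";
import { join } from "node:path";

// Hypothetical helper: mirrors transcripts between the SDK's directory and durable storage.
class TranscriptSync {
  private readonly sdkDir: string;
  private readonly durableDir: string;

  constructor(sdkDir: string, durableDir: string) {
    this.sdkDir = sdkDir;
    this.durableDir = durableDir;
  }

  // Call after each completed turn. Returns false if there is nothing to back up.
  backup(sessionId: string): boolean {
    return this.copy(sessionId, this.sdkDir, this.durableDir);
  }

  // Call before resuming a session. Returns false if no backup exists.
  restore(sessionId: string): boolean {
    return this.copy(sessionId, this.durableDir, this.sdkDir);
  }

  private copy(sessionId: string, fromDir: string, toDir: string): boolean {
    // Reject IDs that could escape the directory, such as "../secret".
    if (!/^[\w-]+$/.test(sessionId)) {
      throw new Error(`Invalid session ID: ${sessionId}`);
    }
    const fileName = `${sessionId}.jsonl`; // assumed naming scheme
    const source = join(fromDir, fileName);
    if (!existsSync(source)) return false;

    mkdirSync(toDir, { recursive: true });
    writeFileSync(join(toDir, fileName), readFileSync(source));
    return true;
  }
}
```

Each stored chat would also need to record its session ID so the server knows which transcript to restore.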
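
For authorization, each chat needs an owner, and each request needs to be checked against it. This is a minimal sketch of an Express-style middleware, assuming an earlier authentication step sets `req.userId` and the route has a `chatId` parameter; those names, `requireChatOwner`, and `ownerOf` are hypothetical.

```typescript
// Minimal stand-ins for the Express request and response types.
// userId is assumed to be set by an earlier authentication step.
type ChatRequest = { userId?: string; params: { chatId: string } };
type StatusResponse = { sendStatus(code: number): unknown };

// Hypothetical middleware factory: ownerOf looks up the user who owns a chat.
function requireChatOwner(ownerOf: (chatId: string) => string | undefined) {
  return (req: ChatRequest, res: StatusResponse, next: () => void): void => {
    if (!req.userId) {
      res.sendStatus(401); // not signed in
      return;
    }
    if (ownerOf(req.params.chatId) !== req.userId) {
      res.sendStatus(404); // same status for missing chats and other users' chats
      return;
    }
    next();
  };
}
```

Returning 404 instead of 403 avoids revealing which chat IDs exist. WebSocket connections would likely need the same ownership check applied separately.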

## Demo

![Demo](demo.gif)